# Modifications to Microsoft Playwright Source

This file tracks all modifications made to files derived from or inspired by Microsoft Playwright source code.

## Modified Files

### browser_use_demo/browser_tool_utils/browser_dom_script.js
- **Date Modified**: 9/23/25
- **Original Source**: https://github.com/microsoft/playwright/blob/main/packages/injected/src/ariaSnapshot.ts
- **Nature of Changes**: Adapted Playwright's accessibility tree generation for use with the browser tools API. Implemented tree extraction with element reference tracking, visibility filtering, and YAML-formatted output.
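
A minimal Python sketch of how reference tracking, visibility filtering, and YAML-style output can fit together in one tree walk. The real script is JavaScript and walks the live DOM; the `Node` class, the `snapshot` function, and the `ref_N` naming scheme are hypothetical and not taken from it.

```python
import json
from dataclasses import dataclass, field


@dataclass
class Node:
    """Hypothetical stand-in for a DOM element and its accessibility data."""

    role: str
    name: str = ""
    visible: bool = True
    children: list["Node"] = field(default_factory=list)


def snapshot(root: Node) -> tuple[str, dict[str, Node]]:
    """Return a YAML-style outline and a map from reference ID to node."""
    refs: dict[str, Node] = {}
    lines: list[str] = []

    def visit(node: Node, depth: int) -> None:
        # Visibility filtering: skip a hidden node and its whole subtree.
        if not node.visible:
            return
        # Reference tracking (the ref_N format is an assumption).
        ref = f"ref_{len(refs) + 1}"
        refs[ref] = node
        # Names are only JSON-quoted here; strict YAML would need more escaping.
        label = f" {json.dumps(node.name)}" if node.name else ""
        suffix = ":" if any(child.visible for child in node.children) else ""
        lines.append(f"{'  ' * depth}- {node.role}{label} [ref={ref}]{suffix}")
        for child in node.children:
            visit(child, depth + 1)

    visit(root, 0)
    return "\n".join(lines), refs


page = Node("main", children=[
    Node("button", "Save"),
    Node("dialog", "Confirm", visible=False),
])
outline, refs = snapshot(page)
print(outline)
# - main [ref=ref_1]:
#   - button "Save" [ref=ref_2]
```

Keeping the reference map lets a later action target `ref_2` directly instead of searching the page again.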

### browser_use_demo/browser_tool_utils/browser_element_script.js
- **Date Modified**: 9/23/25
- **Original Source**: Microsoft Playwright element interaction patterns
- **Nature of Changes**: Implemented element lookup and interaction logic inspired by Playwright's approach to reliable element targeting and coordinate calculation.

### browser_use_demo/tools/browser.py
- **Date Modified**: 9/23/25
- **Original Source**: Microsoft Playwright click emulation implementation
- **Nature of Changes**: Developed click emulation methods, consulting the Playwright source code during debugging to ensure reliable mouse interactions.
- **Date Modified**: 10/6/25
- **Nature of Changes**:
  - Fixed the path to the `browser_tool_utils` directory. Changed `Path(__file__).parent / "browser_tool_utils"` to `Path(__file__).parent.parent / "browser_tool_utils"` so the JavaScript utility files are found.
  - Initialized the missing `cdp_url` attribute in `__init__` to prevent an `AttributeError` in the cleanup method.
  - Fixed the import path for `browser_key_map`. Changed `.browser_tool_utils.browser_key_map` to `..browser_tool_utils.browser_key_map` so `KEY_MAP` imports correctly.
- **Date Modified**: 10/14/25
- **Nature of Changes**:
  - Changed the `_scroll` and `_scroll_to` methods to return a screenshot after scrolling. Added a 0.5s stabilization delay before the screenshot so it shows the new viewport content. This gives the model visual feedback after scroll actions, consistent with the behavior of the `navigate` action.
- **Date Modified**: 12/19/25
- **Nature of Changes**:
  - Added a `hover` action that moves the mouse cursor without clicking, using Playwright's `mouse.move()` API. Useful for revealing tooltips and dropdown menus or triggering hover states.
  - Added an `execute_js` action that runs JavaScript in the page context, using Playwright's `page.evaluate()` API. Returns the result of the last expression.
- **Date Modified**: 1/18/26
- **Nature of Changes**:
  - Added a clarifying comment in the `options` property. It explains that this implementation uses fixed 1920x1080 dimensions with empirical coordinate correction, and directs users to the "Handle coordinate scaling" section of the computer use documentation for the recommended client-side downscaling approach.
- **Date Modified**: 9/29/26
- **Nature of Changes**:
  - Removed the `temperature` argument from the `find` action's `messages.create()` call. Versions 1.0 and later of the `anthropic` SDK no longer accept it, and the resulting `TypeError` was swallowed, so `find` always fell back to plain text search.
  - Moved the `find` action's model from the retired `claude-3-5-sonnet-20241022`, which returns 404, to `claude-sonnet-5-5`. That error was swallowed the same way.
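
The 10/6/25 path and import fixes share one cause: `browser.py` lives in `tools/`, while `browser_tool_utils/` is a sibling of `tools/`. A minimal sketch that resolves the old and new forms, assuming a repository-relative path in place of `__file__` and that the package name mirrors the directory layout.

```python
from importlib.util import resolve_name
from pathlib import PurePosixPath

# Assumption: a relative path stands in for __file__.
module_file = PurePosixPath("browser_use_demo/tools/browser.py")

old_dir = module_file.parent / "browser_tool_utils"
new_dir = module_file.parent.parent / "browser_tool_utils"
print(old_dir)  # browser_use_demo/tools/browser_tool_utils
print(new_dir)  # browser_use_demo/browser_tool_utils

# Assumption: the module's package name mirrors its directory.
package = "browser_use_demo.tools"

# One leading dot means the current package; two dots mean its parent.
old_import = resolve_name(".browser_tool_utils.browser_key_map", package)
new_import = resolve_name("..browser_tool_utils.browser_key_map", package)
print(old_import)  # browser_use_demo.tools.browser_tool_utils.browser_key_map
print(new_import)  # browser_use_demo.browser_tool_utils.browser_key_map
```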
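
The scroll, `hover`, and `execute_js` behavior from the 10/14/25 and 12/19/25 entries can be sketched as follows. `page` is a `Page` from Playwright's async Python API; the standalone function signatures are hypothetical and differ from the methods in `browser.py`.

```python
import asyncio
from typing import Any

STABILIZATION_DELAY_S = 0.5  # Delay described in the 10/14/25 entry.


# Hypothetical signatures; `page` is an async Playwright Page.
async def screenshot_after_scroll(page: Any) -> bytes:
    """After a scroll, wait for the viewport to settle, and return a screenshot."""
    await asyncio.sleep(STABILIZATION_DELAY_S)
    return await page.screenshot()


async def hover(page: Any, x: float, y: float) -> None:
    """Move the cursor without pressing a button."""
    await page.mouse.move(x, y)


async def execute_js(page: Any, script: str) -> Any:
    """Evaluate `script` in the page context and return its result."""
    return await page.evaluate(script)
```

For example, `await execute_js(page, "document.title")` would return the current page title.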
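
The client-side downscaling mentioned in the 1/18/26 entry generally means sending the model a smaller screenshot and scaling its coordinates back up before acting. A minimal sketch of that second step, assuming a hypothetical 1280x720 screenshot size and `to_screen` helper; it is not the empirical correction used in `browser.py`.

```python
SCREEN_SIZE = (1920, 1080)  # Fixed dimensions from the 1/18/26 entry.
MODEL_SIZE = (1280, 720)  # Hypothetical size of the downscaled screenshot.


def to_screen(x: int, y: int) -> tuple[int, int]:
    """Hypothetical helper: map screenshot coordinates to screen pixels."""
    scale_x = SCREEN_SIZE[0] / MODEL_SIZE[0]
    scale_y = SCREEN_SIZE[1] / MODEL_SIZE[1]
    return round(x * scale_x), round(y * scale_y)


# The center of the downscaled image maps to the center of the screen.
print(to_screen(640, 360))  # (960, 540)
```

Because the client chooses the downscaled size, the scale factors are known exactly and do not have to be estimated.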
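
Both 9/29/26 bugs stayed hidden because the error was swallowed and `find` still returned a fallback result. A minimal sketch of that failure mode, using a hypothetical `fake_create` stub rather than the real `messages.create()` signature; the logging call is not part of the recorded change.

```python
import logging

logger = logging.getLogger(__name__)


def fake_create(*, model: str, prompt: str) -> str:
    """Hypothetical stub, not the SDK signature. It has no `temperature` parameter."""
    return f"{model} result for {prompt}"


def find(query: str, **extra: object) -> str:
    """Hypothetical simplification of the `find` action."""
    try:
        return fake_create(model="claude-sonnet-5-5", prompt=query, **extra)
    except TypeError:
        # The TypeError is swallowed here.
        # Without this log line the caller only sees a plausible fallback.
        logger.warning("model call failed, using text search", exc_info=True)
        return f"text search for {query}"


print(find("login button", temperature=0))  # text search for login button
print(find("login button"))  # claude-sonnet-5-5 result for login button
```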
