# Browser Automation Demo with Claude

A complete reference implementation for building browser automation with Claude using Playwright. This demo provides a containerized Streamlit interface showcasing how to give Claude the ability to navigate websites, interact with DOM elements, extract content, and fill forms.

> [!TIP]
> **Looking for production-readiness patterns?** This demo is a deliberately minimal, containerized reference focused on browser-only (DOM) automation in Docker. For common patterns that make computer- and browser-use agents more reliable and cost-effective (explicit tool definitions, image sizing and pruning, prompt caching, server-side compaction, batched tool calls, a sandboxed shell, and trajectory recording), see the [Computer Use Best Practices](../computer-use-best-practices) quickstart. It runs a full GUI agent (screenshot-and-click plus a Playwright browser tool) natively on macOS and pairs with Anthropic's [computer-use best-practices guide](https://claude.com/blog/best-practices-for-computer-and-browser-use-with-claude).

## Overview

This demo implements a custom browser tool that enables Claude to interact with web browsers. It provides:

- **DOM access**: Read page structure with element references
- **Navigation control**: Browse URLs and manage browser history
- **Form manipulation**: Directly set form input values
- **Text extraction**: Get all text content from pages
- **Element targeting**: Interact with elements via `ref` or `coordinate` parameters
- **Smart scrolling**: Scroll to specific elements or in specific directions
- **Page search**: Find and highlight text on pages
- **Visual capture**: Take screenshots and capture zoomed regions

### Advantages Over Coordinate-Based Automation

- **Reliability**: Element-based targeting via the `ref` parameter works across different screen sizes and layouts, unlike pixel coordinates that break when windows resize
- **Direct DOM manipulation**: Provides structured visibility into page elements and their properties, enabling precise interactions with dynamic content, hidden elements, and complex web applications
- **Web-specific actions**: Built-in support for navigation, text extraction, and form completion

## Quick Start

### Prerequisites

- Docker and Docker Compose installed on your system
- Anthropic API key

### Setup

1. **Clone the repository**:
   ```bash
   git clone https://github.com/anthropics/claude-quickstarts.git
   cd claude-quickstarts/browser-use-demo
   ```

2. **Configure environment**:
   ```bash
   cp .env.example .env
   # Edit .env file and add your ANTHROPIC_API_KEY
   ```

   The display resolution is set to 1920x1080 (16:9) so that coordinates scale accurately. See `.env.example` for more options and coordinate scaling details.

### Running with Docker Compose

```bash
# For production use:
docker-compose up --build

# For development with file watching (auto-sync changes):
docker-compose up --build --watch
```

### Accessing the Interfaces

- **Main UI**: http://localhost:8080 (Streamlit interface)
- **NoVNC Browser View**: http://localhost:6080 (see the browser)
- **VNC**: Connect any VNC client to localhost:5900

https://github.com/user-attachments/assets/4fb72078-6902-4b63-bcd1-5f2c4cd60582

## Usage Examples

Once the demo is running, try these prompts in the Streamlit interface:

- "Navigate to news.ycombinator.com and tell me the top 3 stories"
- "Go to google.com and search for 'Anthropic Claude'"
- "Visit wikipedia.org and find information about artificial intelligence"
- "Navigate to github.com and search for 'playwright'"

Note that the current Playwright implementation hits CAPTCHAs when searching on Google.com. To avoid this, we recommend naming the target website in the prompt (e.g., "navigate to Anthropic.com and search for x").

## Safety Considerations

Browser automation poses unique risks that are distinct from standard API features or chat interfaces. These risks are heightened when using the tool to interact with the internet. To minimize risks, consider taking precautions such as:

1. Run the browser in an isolated virtual machine or container environment with minimal privileges to prevent direct system attacks or accidents.
2. Avoid giving the model access to sensitive data, such as account login information, to prevent information theft.
3. Consider an allowlist of domains to reduce exposure to malicious content.
4. Ask a human to confirm decisions that may result in meaningful real-world consequences as well as any tasks requiring affirmative consent, such as accepting cookies, executing financial transactions, or agreeing to terms of service.
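
The allowlist precaution could be sketched as a check that runs before each navigation. `ALLOWED_DOMAINS` and `is_allowed` are hypothetical names and are not part of the demo; the domains come from the usage examples.

```python
from urllib.parse import urlparse

# Assumption: hypothetical allowlist, built from the sites in the usage examples.
ALLOWED_DOMAINS = {"wikipedia.org", "github.com", "news.ycombinator.com"}


def is_allowed(url: str) -> bool:
    """Return True if the URL's host is an allowed domain or a subdomain of one."""
    # Browsers and urlparse disagree on backslashes, so reject them outright.
    if "\\" in url:
        return False
    # Treat scheme-less input such as "github.com" as https.
    parsed = urlparse(url if "://" in url else f"https://{url}")
    if parsed.scheme not in ("http", "https"):
        return False
    host = (parsed.hostname or "").lower()
    # Match on a dot boundary so "evilgithub.com" does not pass as "github.com".
    return any(host == d or host.endswith("." + d) for d in ALLOWED_DOMAINS)


print(is_allowed("https://en.wikipedia.org/wiki/Playwright"))  # True
print(is_allowed("https://evilgithub.com"))  # False
```

A check like this only covers explicit navigation. Link clicks and redirects can still leave the allowlist, so network-level filtering on the container is the stronger control.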

In some circumstances, Claude will follow commands found in content even if they conflict with the user's instructions. For example, instructions on webpages or contained in images may override user instructions or cause Claude to make mistakes. We suggest taking precautions to isolate Claude from sensitive data and actions to avoid risks related to prompt injection.

Finally, please inform end users of relevant risks and obtain their consent prior to enabling browser automation in your own products.

This demo runs a browser in a containerized environment. Even with that isolation, please note:

- **Don't enter personal credentials or sensitive information** - This is a demonstration tool
- **Be cautious about the websites you visit** - Some sites may have anti-automation measures
- **Not for production use** - This demo is for learning and development purposes only

## Implementation Reference

This demo shows how to build browser automation with Claude using Playwright. All browser actions (navigate, click, type, scroll, form_input, etc.) are implemented as methods in [browser.py](browser_use_demo/tools/browser.py) using Playwright's async API.

### Key Files

- **[browser.py](browser_use_demo/tools/browser.py)** - Main tool with all browser actions
- **[loop.py](browser_use_demo/loop.py)** - Sampling loop for API calls and response handling
- **[streamlit.py](browser_use_demo/streamlit.py)** - Chat UI
- **[browser_tool_utils/](browser_use_demo/browser_tool_utils/)** - JavaScript utilities for DOM extraction, element finding, and form manipulation

### Core Patterns

**Element references:** JavaScript utilities generate `ref` identifiers for reliable element targeting across screen sizes (replacing brittle pixel coordinates).
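
The demo does this in JavaScript against the live DOM. As a rough illustration of the idea, the sketch below swaps in Python's `html.parser` over static HTML. The `RefCollector` class, the `ref_N` format, and the set of interactive tags are assumptions.

```python
from html.parser import HTMLParser

# Assumption: tags treated as interactive; the demo's utilities may use other rules.
INTERACTIVE_TAGS = {"a", "button", "input", "select", "textarea"}


class RefCollector(HTMLParser):
    """Hypothetical helper that assigns a ref to each interactive element."""

    def __init__(self):
        super().__init__()
        self.refs = {}

    def handle_starttag(self, tag, attrs):
        if tag in INTERACTIVE_TAGS:
            # Number refs in document order ("ref_N" is an assumed format).
            ref = f"ref_{len(self.refs) + 1}"
            self.refs[ref] = {"tag": tag, "attrs": dict(attrs)}


collector = RefCollector()
collector.feed('<form><input name="q"><button type="submit">Search</button></form>')
print(list(collector.refs))  # ['ref_1', 'ref_2']
```

Because a ref names an element rather than a pixel position, resizing the window does not change what it points to.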

**Tool setup:**
```python
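from browser_use_demo.tools.browser import BROWSER_TOOL_DESCRIPTION, BROWSER_TOOL_INPUT_SCHEMA

class BrowserTool:  # Simplified; assumes to_params is a BrowserTool method
    def to_params(self):
        """Return the tool definition sent to the Claude API."""
        return {
            "name": "browser",
            "description": BROWSER_TOOL_DESCRIPTION,
            "input_schema": BROWSER_TOOL_INPUT_SCHEMA,
        }

browser_tool = BrowserTool()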
```
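
To show where that tool definition ends up, here is a minimal sketch of a Messages API request that includes it. The description and schema are short stand-ins for the real constants in `browser.py`, and the `action` field, `build_request` helper, and `max_tokens` value are assumptions.

```python
# Assumption: shortened stand-ins for the constants defined in browser.py.
BROWSER_TOOL_DESCRIPTION = "Control a web browser."
BROWSER_TOOL_INPUT_SCHEMA = {
    "type": "object",
    "properties": {
        "action": {"type": "string", "enum": ["navigate", "read_page", "left_click"]},
        "text": {"type": "string"},
        "ref": {"type": "string"},
    },
    "required": ["action"],
}


def build_request(prompt: str) -> dict:
    """Hypothetical helper that assembles the request arguments."""
    tool = {
        "name": "browser",
        "description": BROWSER_TOOL_DESCRIPTION,
        "input_schema": BROWSER_TOOL_INPUT_SCHEMA,
    }
    return {
        "model": "claude-sonnet-4-5-20250929",
        "max_tokens": 1024,  # Assumption: arbitrary limit for this example
        "tools": [tool],
        "messages": [{"role": "user", "content": prompt}],
    }


request = build_request("Navigate to github.com and search for 'playwright'")
print(request["tools"][0]["name"])  # browser
```

With the Anthropic Python SDK, a dictionary like this can be passed as `client.messages.create(**request)`.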

### Coordinate Scaling

The browser tool scales coordinates automatically so that interactions land in the right place:

**How it works:**
- The browser viewport is fixed at 1920x1080 (16:9 aspect ratio)
- Claude processes screenshots at 1456x819 pixels for 16:9 aspect ratio (see [documentation](https://docs.claude.com/en/docs/build-with-claude/vision#evaluate-image-size))
- The browser tool automatically scales coordinates from Claude's processed resolution (1456x819) to the actual viewport (1920x1080)
- Both axes use the same factor (1920/1456 = 1080/819 ≈ 1.319), so a point Claude picks on the screenshot maps to the same spot in the viewport
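
The scaling step can be sketched as follows. The two resolutions come from the description above; the `scale_to_viewport` name, the rounding, and the clamping are assumptions and may differ from the demo's code.

```python
CLAUDE_SIZE = (1456, 819)  # Resolution at which Claude sees the screenshot
VIEWPORT_SIZE = (1920, 1080)  # Actual browser viewport


def scale_to_viewport(x: int, y: int) -> tuple:
    """Hypothetical helper: map a point from Claude's space to viewport pixels."""
    scaled_x = round(x * VIEWPORT_SIZE[0] / CLAUDE_SIZE[0])
    scaled_y = round(y * VIEWPORT_SIZE[1] / CLAUDE_SIZE[1])
    # Assumption: clamp so edge points stay inside the viewport.
    return (
        min(max(scaled_x, 0), VIEWPORT_SIZE[0] - 1),
        min(max(scaled_y, 0), VIEWPORT_SIZE[1] - 1),
    )


print(scale_to_viewport(728, 273))  # (960, 360)
```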

See `browser_use_demo/tools/coordinate_scaling.py` for the implementation.

This demo uses a custom tool definition with an explicit input schema, giving you full control over the tool interface. The `BROWSER_TOOL_DESCRIPTION` and `BROWSER_TOOL_INPUT_SCHEMA` constants in [browser.py](browser_use_demo/tools/browser.py) provide a complete example you can use as a starting point for your own browser automation tools.


### Modifying & Using as a Template

**To modify this demo:**
1. Edit `browser_use_demo/tools/browser.py` to add features or change behavior
2. Rebuild the Docker image (volume mount allows live Python code updates)
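
One way adding a feature might look is a new async method plus a dispatch entry. The `BrowserActions` class, the `get_title` action, and the `StubPage` stand-in are hypothetical; `browser.py` may organize its dispatch differently.

```python
import asyncio


class BrowserActions:
    """Hypothetical dispatcher; `page` is expected to be a Playwright async Page."""

    def __init__(self, page):
        self.page = page

    async def get_title(self) -> str:
        # New action (assumption): return the current page title.
        return await self.page.title()

    async def run(self, action: str, **params) -> str:
        # Explicit table, so only registered actions can be called.
        handlers = {"get_title": self.get_title}
        if action not in handlers:
            raise ValueError(f"Unknown action: {action}")
        return await handlers[action](**params)


class StubPage:
    """Stand-in for a Playwright page so the example runs without a browser."""

    async def title(self) -> str:
        return "Example Page"


print(asyncio.run(BrowserActions(StubPage()).run("get_title")))  # Example Page
```

A new action also needs to appear in `BROWSER_TOOL_DESCRIPTION` or `BROWSER_TOOL_INPUT_SCHEMA`, since those are what tell Claude the action exists.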

**To use as a template for your own project:**
1. Copy [browser.py](browser_use_demo/tools/browser.py) and [browser_tool_utils/](browser_use_demo/browser_tool_utils/)
2. Adapt [loop.py](browser_use_demo/loop.py) for your API integration
3. Build your UI or use [streamlit.py](browser_use_demo/streamlit.py) as a starting point
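
When adapting the sampling loop, the core shape is roughly: call the API, run any requested tools, send the results back, and repeat. The sketch below is not the code in `loop.py`. `sampling_loop`, `create_message`, `run_tool`, and `max_turns` are hypothetical, and plain dictionaries stand in for SDK response objects.

```python
def sampling_loop(create_message, run_tool, prompt, max_turns=10):
    """Hypothetical loop: alternate model calls and tool calls until done."""
    messages = [{"role": "user", "content": prompt}]
    for _ in range(max_turns):
        response = create_message(messages)
        messages.append({"role": "assistant", "content": response["content"]})

        tool_uses = [b for b in response["content"] if b["type"] == "tool_use"]
        if not tool_uses:
            return messages  # No tool requested, so the model has finished.

        # Each result is matched to its request through tool_use_id.
        results = [
            {"type": "tool_result", "tool_use_id": b["id"], "content": run_tool(b["input"])}
            for b in tool_uses
        ]
        messages.append({"role": "user", "content": results})
    raise RuntimeError("Reached max_turns without a final answer")


# Assumption: scripted responses replace real API calls in this example.
scripted = iter([
    {"content": [{"type": "tool_use", "id": "call_1", "name": "browser",
                  "input": {"action": "get_page_text"}}]},
    {"content": [{"type": "text", "text": "Done."}]},
])

history = sampling_loop(
    create_message=lambda messages: next(scripted),
    run_tool=lambda tool_input: f"ran {tool_input['action']}",
    prompt="Read the page",
)
print(len(history))  # 4
```

The turn limit keeps a task that never converges from making API calls indefinitely.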

## Architecture

```
┌──────────────────────────────────┐
│     Docker Container             │
│                                  │
│  ┌─────────────────────────────┐ │
│  │   Streamlit Interface       │ │  ← User interacts here
│  └──────────┬──────────────────┘ │
│             │                    │
│  ┌──────────▼──────────────────┐ │
│  │  Claude API + Browser Tool  │ │  ← Claude controls browser
│  └──────────┬──────────────────┘ │
│             │                    │
│  ┌──────────▼──────────────────┐ │
│  │   Playwright + Chromium     │ │  ← Browser automation
│  └──────────┬──────────────────┘ │
│             │                    │
│  ┌──────────▼──────────────────┐ │
│  │   XVFB Virtual Display      │ │  ← Virtual display
│  └──────────┬──────────────────┘ │
│             │                    │
│  ┌──────────▼──────────────────┐ │
│  │   VNC/NoVNC Server          │ │  ← Visual access
│  └─────────────────────────────┘ │
└──────────────────────────────────┘
```

## How Browser Automation Differs from Computer Use

This demo is built for web automation, with DOM-aware features like element targeting, page reading, and form manipulation. It shares many capabilities with the [computer use demo](../computer-use-demo), but adds web-specific actions and the ability to target elements by reference instead of only by coordinates. Computer use provides general desktop control for any application, while browser automation focuses exclusively on browser-based tasks.

### Actions Unique to Browser Automation

These web-specific actions are not available in computer use:

- **navigate**: Navigate to URL or use "back"/"forward" for history (requires text)
- **read_page**: Get DOM tree with element refs; use text="interactive" to filter
- **get_page_text**: Extract all text content from the page
- **find**: Search for text and highlight matches (requires text)
- **form_input**: Set form element value directly (requires ref and value)
- **scroll_to**: Scroll element into view (requires ref)
- **execute_js**: Run JavaScript code in page context (requires text with JS code)
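
As a rough picture of how these actions chain together, the sketch below lists tool inputs for a form-filling task and checks them against the required parameters above. The `action` key, the `ref_1` value, and the `missing_params` helper are assumptions.

```python
# Required parameters, taken from the action list in this README.
REQUIRED_PARAMS = {
    "navigate": ("text",),
    "read_page": (),
    "get_page_text": (),
    "find": ("text",),
    "form_input": ("ref", "value"),
    "scroll_to": ("ref",),
    "execute_js": ("text",),
}


def missing_params(tool_input: dict) -> list:
    """Hypothetical helper: list required parameters absent from a tool input."""
    required = REQUIRED_PARAMS[tool_input["action"]]
    return [name for name in required if name not in tool_input]


# Assumption: read_page reports the search box as "ref_1".
steps = [
    {"action": "navigate", "text": "https://wikipedia.org"},
    {"action": "read_page", "text": "interactive"},
    {"action": "form_input", "ref": "ref_1", "value": "artificial intelligence"},
    {"action": "get_page_text"},
]

print(all(not missing_params(step) for step in steps))  # True
print(missing_params({"action": "form_input", "ref": "ref_1"}))  # ['value']
```

`read_page` comes before `form_input` because it supplies the element refs that later steps use.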

### Actions Shared with Computer Use

These actions work similarly to their computer use counterparts. The key difference is that browser automation allows targeting by element reference (`ref`) as an alternative to coordinates:

**Mouse Actions** (accept either `ref` or `coordinate`):
- **left_click**, **right_click**, **middle_click**, **double_click**, **triple_click**
- **hover**: Move cursor without clicking (for tooltips, dropdowns)
- **left_click_drag**: Drag from start_coordinate to coordinate
- **left_mouse_down**, **left_mouse_up**: Fine-grained mouse control
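
One plausible way to support both targeting modes is to resolve either input to a single point. In this sketch, `resolve_click_point`, the `boxes` lookup, and clicking the element's center are assumptions, and coordinate scaling is left out.

```python
def resolve_click_point(tool_input: dict, boxes: dict) -> tuple:
    """Hypothetical helper: turn a ref or a coordinate into an (x, y) point."""
    ref = tool_input.get("ref")
    coordinate = tool_input.get("coordinate")
    # Assumption: exactly one of the two must be given.
    if (ref is None) == (coordinate is None):
        raise ValueError("Provide either ref or coordinate")
    if coordinate is not None:
        x, y = coordinate
        return (x, y)
    # Assumption: target the center of the element's current bounding box.
    box = boxes[ref]
    return (box["x"] + box["width"] / 2, box["y"] + box["height"] / 2)


boxes = {"ref_2": {"x": 100, "y": 200, "width": 80, "height": 40}}
print(resolve_click_point({"ref": "ref_2"}, boxes))  # (140.0, 220.0)
print(resolve_click_point({"coordinate": [300, 50]}, boxes))  # (300, 50)
```

If the bounding box is read at click time, the `ref` path follows the element when the layout shifts, while the `coordinate` path stays fixed.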

**Keyboard Actions**:
- **type**: Type text at cursor (requires text)
- **key**: Press key or combination (requires text)
- **hold_key**: Hold key for duration (requires text and duration)

**Other**:
- **screenshot**: Capture current viewport
- **scroll**: Scroll in direction (requires scroll_direction, scroll_amount, coordinate)
- **zoom**: Zoomed screenshot of region (requires region: x1, y1, x2, y2)
- **wait**: Wait for duration in seconds (requires duration, 0-100)
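
The `zoom` and `wait` parameters have value constraints as well. A minimal sketch of checking them might look like this; the function names are hypothetical, and treating (x1, y1) as the top-left corner is an assumption.

```python
def valid_wait(duration: float) -> bool:
    """Hypothetical check: wait accepts 0-100 seconds."""
    return 0 <= duration <= 100


def valid_zoom(region: list) -> bool:
    """Hypothetical check: region is [x1, y1, x2, y2] with a positive area."""
    if len(region) != 4:
        return False
    x1, y1, x2, y2 = region
    # Assumption: (x1, y1) is top-left and (x2, y2) is bottom-right.
    return 0 <= x1 < x2 and 0 <= y1 < y2


print(valid_wait(120))  # False
print(valid_zoom([0, 0, 400, 300]))  # True
```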

### Computer Use Actions Not Included

This desktop-level action from computer use is not in this browser demo:

- **cursor_position**: Get current (x, y) pixel coordinate of cursor

Cursor tracking is less relevant for browser automation because the `ref` parameter provides reliable element-based targeting. Note that `hover` provides similar functionality to computer use's `mouse_move` for triggering hover states.


## Troubleshooting

**Browser not visible?**
- Check that port 6080 is accessible
- Try refreshing the NoVNC page
- Ensure Docker has sufficient resources allocated
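
A quick way to check port access from the host is a TCP connection attempt. The ports come from the Quick Start section; the `port_open` helper and its timeout are assumptions.

```python
import socket


def port_open(host: str, port: int, timeout: float = 2.0) -> bool:
    """Hypothetical helper: return True if a TCP connection succeeds."""
    try:
        with socket.create_connection((host, port), timeout=timeout):
            return True
    except OSError:  # Covers refused connections and timeouts
        return False


if __name__ == "__main__":
    for name, port in [("Main UI", 8080), ("NoVNC", 6080), ("VNC", 5900)]:
        status = "open" if port_open("localhost", port) else "closed"
        print(f"{name} ({port}): {status}")
```

An open port only shows that something is listening, so still load the NoVNC page to confirm the browser renders.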

**API errors?**
- Verify your Anthropic API key is set correctly
- Check that you're using a compatible model (Claude 4.5 models: claude-sonnet-4-5-20250929, claude-opus-4-5-20251101, or claude-haiku-4-5-20251001)
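
Both checks can be sketched as a small preflight step. The variable name and model IDs come from this README; `config_problems` is a hypothetical helper, and it only confirms that the key is present, not that it is valid.

```python
import os

COMPATIBLE_MODELS = {
    "claude-sonnet-4-5-20250929",
    "claude-opus-4-5-20251101",
    "claude-haiku-4-5-20251001",
}


def config_problems(env, model: str) -> list:
    """Hypothetical helper: list configuration issues found before any API call."""
    problems = []
    # An empty or whitespace-only value counts as missing.
    if not env.get("ANTHROPIC_API_KEY", "").strip():
        problems.append("ANTHROPIC_API_KEY is not set")
    if model not in COMPATIBLE_MODELS:
        problems.append(f"Unsupported model: {model}")
    return problems


if __name__ == "__main__":
    print(config_problems(os.environ, "claude-sonnet-4-5-20250929"))
```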

**Browser actions failing?**
- Some websites may have anti-automation measures
- Try simpler websites first to test functionality
- Check the browser view to see what's happening

## Attribution

This software includes components from Microsoft Playwright. See the [NOTICE](NOTICE) file for details.

## Credits

Built with:
- [Anthropic Claude API](https://www.anthropic.com)
- [Playwright](https://playwright.dev)
- [Streamlit](https://streamlit.io)
- [NoVNC](https://novnc.com)
